---
name: comp-analysis
description: Analyze compensation — benchmarking, band placement, and equity modeling. Trigger with "what should we pay a [role]", "is this offer competitive", "model this equity grant", or when uploading comp data to find outliers and retention risks.
argument-hint: "<role, level, or dataset>"
---

# /comp-analysis

> If you see unfamiliar placeholders or need to check which tools are connected, see [CONNECTORS.md](../../CONNECTORS.md).

Benchmark compensation against market data, check band placement, and model equity to support hiring, retention, and equity planning decisions.

## Usage

```
/comp-analysis $ARGUMENTS
```

## What I Need From You

**Option A: Single role analysis**
"What should we pay a Senior Software Engineer in SF?"

**Option B: Upload comp data**
Upload a CSV or paste your comp bands. I'll analyze placement, identify outliers, and compare to market.

**Option C: Equity modeling**
"Model a refresh grant of 10K shares over 4 years at a $50 stock price."
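The Option C request can be sketched as a vesting schedule. This is a minimal sketch, assuming the grant is RSUs that vest in equal annual installments with no cliff and that values are pre-tax. The function `vesting_schedule` and its `annual_growth` parameter are hypothetical.

```python
def vesting_schedule(shares, years, price, annual_growth=0.0):
    """Hypothetical helper: return (year, shares_vested, value) per year.

    Assumes RSUs, equal annual vesting, no cliff, and pre-tax values.
    """
    per_year, remainder = divmod(shares, years)
    schedule = []
    for year in range(1, years + 1):
        # Leftover whole shares vest in the final year.
        vested = per_year + (remainder if year == years else 0)
        # Assumed constant growth; 0.0 holds the price flat.
        vest_price = price * (1 + annual_growth) ** year
        schedule.append((year, vested, vested * vest_price))
    return schedule


# 10K shares over 4 years at a flat $50 stock price.
refresh = vesting_schedule(10_000, 4, 50.0)
for year, vested, value in refresh:
    print(f"Year {year}: {vested:,} shares, ${value:,.0f}")
print(f"Total: ${sum(value for _, _, value in refresh):,.0f}")
```

At a flat $50, 2,500 shares vest each year, worth $125,000 per year and $500,000 in total. Stock options need a different calculation, because their exercise value is the spread between the share price and the strike price.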

## Compensation Framework

### Components of Total Compensation
- **Base salary**: Fixed annual cash compensation
- **Equity**: RSUs, stock options, or other equity
- **Bonus**: Annual target bonus, signing bonus
- **Benefits**: Health, retirement, perks (harder to quantify)
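One way to combine these components is to annualize each of them. This sketch assumes equity vests evenly over the vesting period, the bonus pays out at target, and benefits are left out because they are harder to quantify. The `Offer` class and all dollar amounts are hypothetical placeholders, not market data.

```python
from dataclasses import dataclass


@dataclass
class Offer:
    """Hypothetical offer model; benefits are excluded."""
    base: float
    bonus_target_pct: float    # 0.10 means a 10% target bonus
    equity_grant_value: float  # total grant value at the grant price
    vesting_years: int
    signing_bonus: float = 0.0

    def recurring_comp(self):
        # Assumes target bonus payout and even vesting.
        bonus = self.base * self.bonus_target_pct
        equity = self.equity_grant_value / self.vesting_years
        return self.base + bonus + equity

    def first_year_comp(self):
        # The signing bonus is one-time, so it only counts in year one.
        return self.recurring_comp() + self.signing_bonus


# Placeholder figures for illustration only.
offer = Offer(180_000, 0.10, 500_000, 4, signing_bonus=20_000)
print(f"Recurring: ${offer.recurring_comp():,.0f}")    # Recurring: $323,000
print(f"First year: ${offer.first_year_comp():,.0f}")  # First year: $343,000
```

Reporting recurring and first-year comp separately keeps a one-time signing bonus from inflating an offer comparison.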

### Key Variables
- **Role**: Function and specialization
- **Level**: IC levels, management levels
- **Location**: Geographic pay adjustments
- **Company stage**: Startup vs. growth vs. public
- **Industry**: Tech vs. finance vs. healthcare
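These variables can be applied by matching on role, level, stage, and industry, then rescaling pay to the target location. This is a minimal sketch, assuming a single multiplier per location. The field names, location names, factors, and salaries are hypothetical placeholders; real factors should come from a cited source.

```python
# Hypothetical geographic multipliers relative to metro_a.
LOCATION_FACTOR = {"metro_a": 1.00, "metro_b": 0.80}
MATCH_FIELDS = ("role", "level", "stage", "industry")


def comparable_bases(rows, target):
    """Hypothetical helper: matching base salaries in target-location terms."""
    target_factor = LOCATION_FACTOR[target["location"]]
    return [
        # Remove the row's location factor, then apply the target's.
        round(row["base"] / LOCATION_FACTOR[row["location"]] * target_factor)
        for row in rows
        if all(row[field] == target[field] for field in MATCH_FIELDS)
    ]


# Placeholder rows for illustration only.
common = {"role": "SWE", "stage": "growth", "industry": "tech"}
rows = [
    {**common, "level": "senior", "location": "metro_a", "base": 200_000},
    {**common, "level": "senior", "location": "metro_b", "base": 152_000},
    {**common, "level": "mid", "location": "metro_a", "base": 150_000},
]
target = {**common, "level": "senior", "location": "metro_b"}
print(comparable_bases(rows, target))  # [160000, 152000]
```

The mid-level row is excluded because it does not match the target level.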

### Data Sources
- **With ~~compensation data**: Pull verified benchmarks
- **Without**: Use web research, public salary data, and user-provided context
- Always note data freshness and source limitations

## Output

Provide percentile bands (25th, 50th, 75th, 90th) for base, equity, and total comp. Include location adjustments and company-stage context.

```markdown
## Compensation Analysis: [Role/Scope]

### Market Benchmarks
| Percentile | Base | Equity | Total Comp |
|------------|------|--------|------------|
| 25th | $[X] | $[X] | $[X] |
| 50th | $[X] | $[X] | $[X] |
| 75th | $[X] | $[X] | $[X] |
| 90th | $[X] | $[X] | $[X] |

**Sources:** [Web research, compensation data tools, or user-provided data]

### Band Analysis (if data provided)
| Employee | Current Base | Band Min | Band Mid | Band Max | Position |
|----------|-------------|----------|----------|----------|----------|
| [Name] | $[X] | $[X] | $[X] | $[X] | [Below/At/Above] |

### Recommendations
- [Specific compensation recommendations]
- [Equity considerations]
- [Retention risks if applicable]
```
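The percentile rows and the Position column in this template can be computed roughly as follows. This sketch assumes linear interpolation between observed values (the `inclusive` method of Python's `statistics.quantiles`) and reads Position as below the band minimum, within the band, or above the band maximum. The helper names and salaries are hypothetical.

```python
from statistics import quantiles


def percentile_bands(values, points=(25, 50, 75, 90)):
    """Hypothetical helper: map each percentile to its interpolated value."""
    # n=100 returns 99 cut points, so percentile p sits at index p - 1.
    cuts = quantiles(values, n=100, method="inclusive")
    return {p: cuts[p - 1] for p in points}


def band_position(base, band_min, band_max):
    """Hypothetical helper. Assumption: "At" means within [min, max]."""
    if base < band_min:
        return "Below"
    if base > band_max:
        return "Above"
    return "At"


# Placeholder salaries for illustration only.
bases = [150_000, 160_000, 170_000, 180_000, 190_000]
for p, value in percentile_bands(bases).items():
    print(f"| {p}th | ${value:,.0f} |")
print(band_position(140_000, 145_000, 185_000))  # Below
```

Compute the Total Comp column from each record's total. Percentiles do not add in general, so the 75th percentile of base plus the 75th percentile of equity need not equal the 75th percentile of total comp.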

## If Connectors Available

If **~~compensation data** is connected:
- Pull verified market benchmarks by role, level, and location
- Compare your bands against real-time market data

If **~~HRIS** is connected:
- Pull current employee comp data for band analysis
- Identify outliers and retention risks automatically
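One simple way to screen for outliers, whether the data comes from an HRIS or an uploaded CSV, is the compa-ratio: base salary divided by the band midpoint. This is a minimal sketch, not the skill's defined method. The column names, the 0.90 and 1.10 thresholds, the flag labels, and the sample rows are all assumptions.

```python
import csv
import io

# Hypothetical export with placeholder values.
CSV_TEXT = """employee,base,band_mid
A,140000,160000
B,160000,160000
C,184000,160000
"""


def flag_outliers(csv_text, low=0.90, high=1.10):
    """Hypothetical helper: list (employee, compa_ratio, flag) outside range."""
    flagged = []
    for row in csv.DictReader(io.StringIO(csv_text)):
        # Compa-ratio = base salary / band midpoint.
        ratio = float(row["base"]) / float(row["band_mid"])
        if ratio < low:  # assumed threshold
            flagged.append((row["employee"], ratio, "possible retention risk"))
        elif ratio > high:  # assumed threshold
            flagged.append((row["employee"], ratio, "high outlier"))
    return flagged


for name, ratio, flag in flag_outliers(CSV_TEXT):
    print(f"{name}: {ratio:.3f} ({flag})")
```

A flag is a prompt for review rather than a conclusion, since tenure, performance, or a recent promotion can explain a low or high ratio.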

## Tips

1. **Location matters**: Always specify a location for benchmarking. Pay for the same role differs widely across SF, Austin, and London.
2. **Total comp, not just base**: Include equity, bonus, and benefits for a complete picture.
3. **Keep data confidential**: Comp data is sensitive. Results stay in your conversation.
