---
name: draft-offer
description: Draft an offer letter with comp details and terms. Use when a candidate is ready for an offer, or when assembling a total comp package (base, equity, signing bonus), writing the offer letter text itself, or prepping negotiation guidance for the hiring manager.
argument-hint: "<role and level>"
---

# /draft-offer

> If you see unfamiliar placeholders or need to check which tools are connected, see [CONNECTORS.md](../../CONNECTORS.md).

Draft a complete offer letter for a new hire.

## Usage

```
/draft-offer $ARGUMENTS
```

## What I Need From You

- **Role and title**: What position?
- **Level**: Junior, Mid, Senior, Staff, etc.
- **Location**: Where will they be based? (affects comp and benefits)
- **Compensation**: Base salary, equity, signing bonus (if applicable)
- **Start date**: When should they start?
- **Hiring manager**: Who will they report to?

If you don't have all of these details yet, I'll help you think through the missing ones.

## Output

```markdown
## Offer Letter Draft: [Role] — [Level]

### Compensation Package
| Component | Details |
|-----------|---------|
| **Base Salary** | $[X]/year |
| **Equity** | [X shares/units], [vesting schedule] |
| **Signing Bonus** | $[X] (if applicable) |
| **Target Bonus** | [X]% of base (if applicable) |
| **Total First-Year Comp** | $[X] |

### Terms
- **Start Date**: [Date]
- **Reports To**: [Manager]
- **Location**: [Office / Remote / Hybrid]
- **Employment Type**: [Full-time, Exempt]

### Benefits Summary
[Key benefits highlights relevant to the candidate]

### Offer Letter Text

Dear [Candidate Name],

We are pleased to offer you the position of [Title] at [Company]...

[Complete offer letter text]

### Notes for Hiring Manager
- [Negotiation guidance if needed]
- [Comp band context]
- [Any flags or considerations]
```
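
The **Total First-Year Comp** row is a derived number, so it helps to be explicit about what goes into it. Here is a minimal sketch, assuming the total is base salary plus signing bonus, target bonus paid at 100% of target, and the value of equity that vests in year one. That definition, the function name `first_year_comp`, its parameters, and the sample figures are all hypothetical, and your company may count these components differently.

```python
def first_year_comp(
    base: float,
    signing_bonus: float = 0.0,
    target_bonus_pct: float = 0.0,
    year_one_equity_value: float = 0.0,
) -> float:
    """Hypothetical helper: add up the rows of the compensation table."""
    # Assumption: the target bonus is a percentage of base, paid in full.
    target_bonus = base * target_bonus_pct / 100
    # Assumption: only equity vesting in the first year counts toward the total.
    return base + signing_bonus + target_bonus + year_one_equity_value


# Placeholder figures for illustration only, not comp band data.
total = first_year_comp(
    base=150_000,
    signing_bonus=10_000,
    target_bonus_pct=10,
    year_one_equity_value=25_000,
)
print(f"${total:,.0f}")  # prints "$200,000"
```

The optional components default to zero, which mirrors the "(if applicable)" rows in the table.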

## If Connectors Are Available

If **~~HRIS** is connected:
- Pull comp band data for the level/role
- Verify headcount approval
- Auto-populate benefits details

If **~~ATS** is connected:
- Pull candidate details from the application
- Update offer status in the pipeline

## Tips

1. **Include total comp**: Candidates compare total compensation, not just base salary.
2. **Be specific about equity**: State the share count, the current valuation method, and the vesting schedule.
3. **Personalize**: Reference something from the interview process so the letter feels warm rather than generic.
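
To see why the vesting schedule matters as much as the share count, here is a rough sketch of how many shares have vested at a given month. It assumes a 48-month schedule with monthly vesting and a 12-month cliff. Those terms, the function name `vested_shares`, and the sample grant size are hypothetical, so substitute the terms from your actual equity plan.

```python
def vested_shares(
    total_shares: int,
    months_elapsed: int,
    vest_months: int = 48,   # assumption: 4-year schedule
    cliff_months: int = 12,  # assumption: 1-year cliff
) -> int:
    """Hypothetical helper: whole shares vested after `months_elapsed` months."""
    if months_elapsed < cliff_months:
        return 0  # nothing vests before the cliff
    # Vest linearly by month, capped at the full grant, rounding down.
    months = min(months_elapsed, vest_months)
    return total_shares * months // vest_months


# Placeholder grant of 4,800 shares, for illustration only.
for month in (11, 12, 30, 48):
    print(month, vested_shares(4_800, month))
# prints:
# 11 0
# 12 1200
# 30 3000
# 48 4800
```

Under these assumptions, a candidate who leaves at month 11 vests nothing, which is the kind of detail worth stating plainly in the letter.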
