---
name: interview-prep
description: Create structured interview plans with competency-based questions and scorecards. Trigger with "interview plan for", "interview questions for", "how should we interview", "scorecard for", or when the user is preparing to interview candidates.
---

# Interview Prep

Create structured interview plans to evaluate candidates consistently and fairly.

## Interview Design Principles

1. **Structured**: Ask every candidate for the role the same questions
2. **Competency-based**: Map questions to specific skills and behaviors
3. **Evidence-based**: Use behavioral and situational questions to draw out concrete examples
4. **Diverse panel**: Include multiple perspectives to reduce bias
5. **Scored**: Use rubrics, not gut feelings

## Interview Plan Components

### Role Competencies
Define 4-6 key competencies for the role (e.g., technical skills, communication, leadership, problem-solving).

### Question Bank
For each competency, provide:
- 2-3 behavioral questions ("Tell me about a time...")
- 1-2 situational questions ("How would you handle...")
- Follow-up probes that draw out specifics ("What was your role?", "What was the outcome?")
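
A minimal sketch of how a question bank could be checked against the counts above (4-6 competencies, 2-3 behavioral and 1-2 situational questions each). The names `CompetencyQuestions` and `check_bank` are hypothetical, and requiring at least one probe per competency is an assumption.

```python
from dataclasses import dataclass, field


@dataclass
class CompetencyQuestions:
    """Hypothetical container for one competency's questions."""
    competency: str
    behavioral: list[str] = field(default_factory=list)
    situational: list[str] = field(default_factory=list)
    probes: list[str] = field(default_factory=list)


def check_bank(bank: list[CompetencyQuestions]) -> list[str]:
    """Hypothetical helper: return a list of gaps (empty if none were found)."""
    problems = []
    if not 4 <= len(bank) <= 6:
        problems.append("define 4-6 competencies")
    for entry in bank:
        if not 2 <= len(entry.behavioral) <= 3:
            problems.append(f"{entry.competency}: needs 2-3 behavioral questions")
        if not 1 <= len(entry.situational) <= 2:
            problems.append(f"{entry.competency}: needs 1-2 situational questions")
        # Assumption: at least one follow-up probe per competency.
        if not entry.probes:
            problems.append(f"{entry.competency}: needs follow-up probes")
    return problems


# Illustrative draft with a single, incomplete competency.
draft = [
    CompetencyQuestions(
        competency="communication",
        behavioral=["Tell me about a time you explained a complex topic."],
        situational=["How would you handle a disagreement with a peer?"],
        probes=["What was the outcome?"],
    )
]
print(check_bank(draft))
# ['define 4-6 competencies', 'communication: needs 2-3 behavioral questions']
```

Returning every gap at once, rather than stopping at the first, lets the plan be fixed in one pass.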

### Scorecard
Rate each competency on the same 1-4 scale, and describe the observable behavior that earns each level.
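
One way to represent a scorecard entry, as a sketch: each rating must fall on the 1-4 scale and cite evidence from the interview. The `Rating` class, the level descriptions in `RUBRIC`, the direction of the scale (4 is strongest), and the mandatory evidence field are all assumptions to adapt per role.

```python
from dataclasses import dataclass

# Assumption: illustrative level descriptions, with 4 as the strongest.
RUBRIC = {
    1: "Little or no evidence of the competency",
    2: "Partial evidence, below the role's expectations",
    3: "Clear evidence, meets the role's expectations",
    4: "Strong evidence, exceeds the role's expectations",
}


@dataclass(frozen=True)
class Rating:
    """Hypothetical scorecard entry for one competency."""
    competency: str
    score: int
    evidence: str

    def __post_init__(self) -> None:
        # Reject scores that are not on the shared scale.
        if self.score not in RUBRIC:
            raise ValueError(f"score must be 1-4, got {self.score}")
        # Assumption: a score without supporting notes is not accepted.
        if not self.evidence.strip():
            raise ValueError("evidence is required")

    def describe(self) -> str:
        """Pair the numeric score with its rubric description."""
        return f"{self.competency}: {self.score} ({RUBRIC[self.score]})"


rating = Rating("communication", 3, "Walked through a project trade-off clearly")
print(rating.describe())
# communication: 3 (Clear evidence, meets the role's expectations)
```

A four-point scale has no midpoint, so each interviewer has to lean above or below the bar.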

### Debrief Template
Provide a structured format for interviewers to share their findings and reach a hiring decision.
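
A debrief can start from a per-competency summary of the panel's scores. This sketch averages scores and flags competencies where interviewers disagree. The `summarize` helper, the interviewer labels, the sample scores, and the 2-point disagreement threshold are hypothetical.

```python
from collections import defaultdict
from statistics import fmean


def summarize(ratings: list[tuple[str, str, int]], spread: int = 2) -> dict[str, dict]:
    """Hypothetical helper: summarize (interviewer, competency, score) tuples."""
    scores = defaultdict(list)
    for _interviewer, competency, score in ratings:
        scores[competency].append(score)
    return {
        competency: {
            "mean": fmean(values),
            # Assumption: a gap of `spread` points or more needs discussion.
            "discuss": max(values) - min(values) >= spread,
        }
        for competency, values in scores.items()
    }


# Illustrative scores only.
panel_scores = [
    ("A", "communication", 3),
    ("B", "communication", 4),
    ("A", "leadership", 1),
    ("C", "leadership", 3),
]
summary = summarize(panel_scores)
print(summary["communication"])  # {'mean': 3.5, 'discuss': False}
print(summary["leadership"])     # {'mean': 2.0, 'discuss': True}
```

The summary sets the agenda for the discussion; the decision itself stays with the panel.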

## Output

Produce a complete interview kit: panel assignment (which interviewer assesses which competency), question bank by competency, scoring rubric, and debrief template.
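
For the panel assignment, a simple round-robin is one possible starting point. This sketch assumes every interviewer can assess every competency, interviewer names are unique, and two interviewers cover each competency; `assign_panel` and the interviewer labels are hypothetical.

```python
from itertools import cycle, islice


def assign_panel(
    competencies: list[str], interviewers: list[str], per_competency: int = 2
) -> dict[str, list[str]]:
    """Hypothetical helper: round-robin interviewers across competencies."""
    # Assumption: names are unique, so consecutive picks are distinct people.
    if not 1 <= per_competency <= len(interviewers):
        raise ValueError("per_competency must be between 1 and the panel size")
    rotation = cycle(interviewers)
    # Each competency takes the next `per_competency` names from the rotation.
    return {c: list(islice(rotation, per_competency)) for c in competencies}


panel = assign_panel(
    ["technical skills", "communication", "leadership", "problem-solving"],
    ["A", "B", "C"],
)
print(panel["technical skills"])  # ['A', 'B']
print(panel["communication"])     # ['C', 'A']
```

Treat the result as a draft and adjust it for interviewer expertise and panel diversity.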
