---
name: onboarding
description: Generate an onboarding checklist and first-week plan for a new hire. Use when someone has a start date coming up and you need to build the pre-start task list (accounts, equipment, buddy), schedule Day 1 and Week 1, or set 30/60/90-day goals for a new team member.
argument-hint: "<new hire name and role>"
---

# /onboarding

> If you see unfamiliar placeholders or need to check which tools are connected, see [CONNECTORS.md](../../CONNECTORS.md).

Generate an onboarding plan for a new team member, covering pre-start tasks through 90-day goals.

## Usage

```
/onboarding $ARGUMENTS
```

## What I Need From You

- **New hire name**: Who's starting?
- **Role**: What position?
- **Team**: Which team are they joining?
- **Start date**: When do they start?
- **Manager**: Who's their manager?

## Output

```markdown
## Onboarding Plan: [Name] — [Role]
**Start Date:** [Date] | **Team:** [Team] | **Manager:** [Manager]

### Pre-Start (Before Day 1)
- [ ] Send welcome email with start date, time, and logistics
- [ ] Set up accounts: email, Slack, [tools for role]
- [ ] Order equipment (laptop, monitor, peripherals)
- [ ] Add to team calendar and recurring meetings
- [ ] Assign onboarding buddy: [Suggested person]
- [ ] Prepare desk or remote setup instructions

### Day 1
| Time | Activity | With |
|------|----------|------|
| 9:00 AM | Welcome and orientation | Manager |
| 10:00 AM | IT setup and tool walkthrough | IT / Buddy |
| 11:00 AM | Team introductions | Team |
| 12:00 PM | Welcome lunch | Manager + Team |
| 1:30 PM | Company overview and values | Manager |
| 3:00 PM | Role expectations and 30/60/90 plan | Manager |
| 4:00 PM | Free time to explore tools and docs | Self |

### Week 1
- [ ] Complete required compliance training
- [ ] Read key documentation: [list for role]
- [ ] Meet 1:1 with each team member
- [ ] Shadow key meetings
- [ ] Receive first small task or project
- [ ] Hold end-of-week check-in with manager

### 30-Day Goals
1. [Goal aligned to role]
2. [Goal aligned to role]
3. [Goal aligned to role]

### 60-Day Goals
1. [Goal]
2. [Goal]

### 90-Day Goals
1. [Goal]
2. [Goal]

### Key Contacts
| Person | Role | Contact For |
|--------|------|-------------|
| [Manager] | Manager | Day-to-day guidance |
| [Buddy] | Onboarding Buddy | Questions, culture, navigation |
| [IT Contact] | IT | Tool access, equipment |
| [HR Contact] | HR | Benefits, policies |

### Tool Access Needed
| Tool | Access Level | Requested |
|------|-------------|-----------|
| [Tool] | [Level] | [ ] |
```
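
The 30/60/90-day goals are easier to track with concrete review dates. A minimal sketch, assuming the offsets are calendar days counted from the start date and that a review landing on a weekend moves to the next Monday (holidays are ignored). The function name `milestone_dates` and the sample start date are hypothetical.

```python
from datetime import date, timedelta


def milestone_dates(start, offsets=(30, 60, 90)):
    """Hypothetical helper: map each day offset to a weekday review date."""
    dates = {}
    for days in offsets:
        # Assumption: offsets are calendar days, not business days.
        due = start + timedelta(days=days)
        # weekday() is 5 for Saturday and 6 for Sunday; roll forward to Monday.
        if due.weekday() >= 5:
            due += timedelta(days=7 - due.weekday())
        dates[days] = due
    return dates


# Hypothetical start date (a Monday).
for days, due in milestone_dates(date(2025, 3, 3)).items():
    print(f"{days}-day review: {due.isoformat()}")
```

With this start date, day 90 falls on a Sunday (June 1), so that review moves to Monday, June 2.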

## If Connectors Available

If **~~HRIS** is connected:
- Pull the new hire's details and the team org chart
- Auto-populate the tool access list based on the role
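
One way to picture the role-based access list is a lookup that adds role-specific tools to a shared baseline and renders rows for the access table in the output template. A minimal sketch, assuming email and Slack are the baseline; the role mappings, access levels, and the names `BASE_TOOLS`, `ROLE_TOOLS`, and `tool_access_rows` are hypothetical, not values from any HRIS.

```python
# Assumption: every new hire gets these; access levels are hypothetical.
BASE_TOOLS = [("Email", "Standard"), ("Slack", "Member")]

# Hypothetical role-to-tool mapping; real values depend on the company.
ROLE_TOOLS = {
    "engineer": [("Source control", "Write"), ("CI system", "Read")],
    "designer": [("Design tool", "Edit")],
}


def tool_access_rows(role):
    """Hypothetical helper: return Markdown table rows for a role."""
    # Unknown roles fall back to the baseline tools only.
    tools = BASE_TOOLS + ROLE_TOOLS.get(role.strip().lower(), [])
    return [f"| {tool} | {level} | [ ] |" for tool, level in tools]


print("\n".join(tool_access_rows("Engineer")))
```

Falling back to the baseline keeps an unrecognized role from being granted access it may not need.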

If **~~knowledge base** is connected:
- Link to relevant onboarding docs, team wikis, and runbooks
- Pull the team's existing onboarding checklist to customize

If **~~calendar** is connected:
- Create Day 1 calendar events and Week 1 meeting invites automatically
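
To show how the Day 1 table maps to calendar events, here is a minimal sketch that emits iCalendar (RFC 5545) text instead of calling a specific connector API. It assumes each session ends when the next begins, the last session lasts one hour, and times are local with no time zone attached. The names `DAY1` and `day1_ics` and the `PRODID` value are hypothetical.

```python
from datetime import date, datetime, time, timedelta, timezone
from uuid import uuid4

# Start times and activities from the Day 1 table.
DAY1 = [
    (time(9, 0), "Welcome and orientation"),
    (time(10, 0), "IT setup and tool walkthrough"),
    (time(11, 0), "Team introductions"),
    (time(12, 0), "Welcome lunch"),
    (time(13, 30), "Company overview and values"),
    (time(15, 0), "Role expectations and 30/60/90 plan"),
    (time(16, 0), "Free time to explore tools and docs"),
]


def day1_ics(start):
    """Hypothetical helper: build an iCalendar document for Day 1."""
    starts = [datetime.combine(start, t) for t, _ in DAY1]
    # Assumption: each event ends at the next start; the last runs one hour.
    ends = starts[1:] + [starts[-1] + timedelta(hours=1)]
    stamp = datetime.now(timezone.utc).strftime("%Y%m%dT%H%M%SZ")
    # The PRODID value is a hypothetical placeholder.
    lines = ["BEGIN:VCALENDAR", "VERSION:2.0", "PRODID:-//example//onboarding//EN"]
    for (_, title), begin, end in zip(DAY1, starts, ends):
        lines += [
            "BEGIN:VEVENT",
            f"UID:{uuid4()}",
            f"DTSTAMP:{stamp}",
            # No trailing Z or TZID, so these are floating local times.
            f"DTSTART:{begin:%Y%m%dT%H%M%S}",
            f"DTEND:{end:%Y%m%dT%H%M%S}",
            # These titles have no commas or semicolons, so no escaping is needed.
            f"SUMMARY:{title}",
            "END:VEVENT",
        ]
    lines.append("END:VCALENDAR")
    # iCalendar content lines are terminated with CRLF.
    return "\r\n".join(lines) + "\r\n"


# Hypothetical start date.
print(day1_ics(date(2025, 3, 3)))
```

The sketch omits attendees, so it produces events rather than invites.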

## Tips

1. **Customize for the role**: An engineer and a designer need different tools, docs, and goals.
2. **Don't overload Day 1**: Focus on setup and relationships. Deep work starts in Week 2.
3. **Assign a buddy**: A go-to person other than the manager gives the new hire a low-pressure place to ask questions.
