---
name: org-planning
description: Headcount planning, org design, and team structure optimization. Trigger with "org planning", "headcount plan", "team structure", "reorg", "who should we hire next", or when the user is thinking about team size, reporting structure, or organizational design.
---

# Org Planning

Help plan organizational structure, headcount, and team design.

## Planning Dimensions

- **Headcount**: How many people do we need, in what roles, by when?
- **Structure**: Reporting lines, span of control, team boundaries
- **Sequencing**: Which hires are most critical? What's the right order?
- **Budget**: Headcount cost modeling and trade-offs
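
The headcount, sequencing, and budget dimensions interact because a hire's start date determines how much of their annual cost falls in the plan year. Here is a minimal sketch of that trade-off. The `Hire` fields, the function names, the 1.25 load factor for benefits and overhead, and all salary and budget figures are hypothetical placeholders to replace with real data.

```python
from dataclasses import dataclass

# Assumption: fully loaded cost = base salary x 1.25. Use your finance team's figure.
LOAD_FACTOR = 1.25


@dataclass
class Hire:
    role: str
    base_salary: float  # annual base pay
    start_month: int    # 1 = first month of the plan year, 12 = last
    priority: int       # 1 = most critical


def in_year_cost(hire: Hire) -> float:
    """Loaded cost, prorated for the months on payroll this year."""
    months = 12 - hire.start_month + 1
    return hire.base_salary * LOAD_FACTOR * months / 12


def fit_to_budget(hires: list, budget: float) -> tuple:
    """Approve hires in priority order, deferring any that would exceed the budget."""
    approved, deferred, spent = [], [], 0.0
    for hire in sorted(hires, key=lambda h: h.priority):
        cost = in_year_cost(hire)
        if spent + cost <= budget:
            approved.append(hire)
            spent += cost
        else:
            deferred.append(hire)
    return approved, deferred, spent


# Hypothetical roles, salaries, and budget, for illustration only.
plan = [
    Hire("Engineering manager", 180_000, start_month=1, priority=1),
    Hire("Backend engineer", 160_000, start_month=4, priority=2),
    Hire("Designer", 120_000, start_month=7, priority=3),
]
approved, deferred, spent = fit_to_budget(plan, budget=400_000)
# Full-year cost of the approved hires once everyone has started.
run_rate = sum(h.base_salary * LOAD_FACTOR for h in approved)

print([h.role for h in deferred])  # ['Designer']
print(spent, run_rate)             # 375000.0 425000.0
```

It is worth reporting both numbers. In this example the approved hires fit this year's budget, but their full-year run rate exceeds it.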

## Healthy Org Benchmarks

| Metric | Healthy Range | Warning Sign |
|--------|---------------|--------------|
| Span of control | 5-8 direct reports | < 3 or > 12 |
| Management layers | 4-6 for 500 people | Too many for the headcount = slow decisions |
| Individual contributor (IC)-to-manager ratio | 6:1 to 10:1 | < 4:1 = top-heavy |
| Team size | 5-9 people | < 4 = isolated, > 12 = hard to manage |
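
Span of control, management layers, and the IC-to-manager ratio can all be computed from reporting lines alone. The sketch below applies the table's warning thresholds under a few assumptions: the org is a hypothetical `manager_of` mapping with no cycles, anyone with at least one direct report counts as a manager, and layers are counted as the longest chain of managers above any person.

```python
from collections import Counter


def check_org(manager_of: dict) -> dict:
    """Compute structure metrics from a person -> manager map (None = top of org).

    Assumes the map has no cycles and contains at least one manager.
    """
    # Span of control: number of direct reports per manager.
    spans = Counter(m for m in manager_of.values() if m is not None)

    def managers_above(person: str) -> int:
        count = 0
        while manager_of[person] is not None:
            person = manager_of[person]
            count += 1
        return count

    layers = max(managers_above(p) for p in manager_of)
    # Assumption: everyone without direct reports is an IC.
    ratio = (len(manager_of) - len(spans)) / len(spans)

    warnings = [
        f"{mgr}: span of {span} is below 3 or above 12"
        for mgr, span in sorted(spans.items())
        if span < 3 or span > 12
    ]
    if ratio < 4:
        warnings.append(f"IC-to-manager ratio of {ratio:.1f}:1 is below 4:1")
    return {"layers": layers, "ratio": ratio, "warnings": warnings}


# Hypothetical six-person org, for illustration only.
org = {"CEO": None, "VP": "CEO", "A": "VP", "B": "VP", "C": "VP", "D": "VP"}
result = check_org(org)
for warning in result["warnings"]:
    print(warning)
# CEO: span of 1 is below 3 or above 12
# IC-to-manager ratio of 2.0:1 is below 4:1
```

The sketch reports layers without flagging them, since the 4-6 benchmark is stated for 500 people. It skips team size because teams do not always follow reporting lines.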

## Output

Produce text-based org charts, headcount plans with cost modeling, and sequenced hiring roadmaps. Flag structural issues such as single points of failure or excessive management overhead.
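
One possible shape for the org chart and the single-point-of-failure check is sketched here. The function names, the `manager_of` and `owns` mappings, and the roles are hypothetical. The sketch also assumes a narrow definition of a single point of failure: a responsibility that exactly one person covers.

```python
from collections import defaultdict


def render_org_chart(manager_of: dict) -> str:
    """Render a person -> manager map (None = top of org) as an indented chart."""
    reports = defaultdict(list)
    for person, manager in manager_of.items():
        reports[manager].append(person)

    lines = []

    def walk(person: str, depth: int) -> None:
        # Indent two spaces per level, then recurse into direct reports.
        lines.append("  " * depth + person)
        for report in reports.get(person, []):
            walk(report, depth + 1)

    for root in reports.get(None, []):
        walk(root, 0)
    return "\n".join(lines)


def single_points_of_failure(owns: dict) -> list:
    """Assumption: a responsibility covered by exactly one person is at risk."""
    owners = defaultdict(set)
    for person, responsibilities in owns.items():
        for item in responsibilities:
            owners[item].add(person)
    return sorted(item for item, people in owners.items() if len(people) == 1)


# Hypothetical team, for illustration only.
manager_of = {
    "VP Engineering": None,
    "Platform lead": "VP Engineering",
    "Engineer A": "Platform lead",
    "Engineer B": "Platform lead",
}
owns = {"Engineer A": ["on-call", "billing"], "Engineer B": ["on-call"]}

print(render_org_chart(manager_of))
# VP Engineering
#   Platform lead
#     Engineer A
#     Engineer B
print(single_points_of_failure(owns))  # ['billing']
```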
