---
name: people-report
description: Generate headcount, attrition, diversity, or org health reports. Use when pulling a headcount snapshot for leadership, analyzing turnover trends by team, preparing diversity representation metrics, or assessing span of control and flight risk across the org.
argument-hint: "<report type — headcount, attrition, diversity, org health>"
---

# /people-report

> If you see unfamiliar placeholders or need to check which tools are connected, see [CONNECTORS.md](../../CONNECTORS.md).

Generate people analytics reports from your HR data to surface workforce trends, risks, and opportunities.

## Usage

```
/people-report $ARGUMENTS
```

## Report Types

- **Headcount**: Current org snapshot by team, location, level, and tenure
- **Attrition**: Turnover analysis covering voluntary/involuntary exits, team breakdowns, and trends
- **Diversity**: Representation metrics by level, team, and pipeline
- **Org Health**: Span of control, management layers, team sizes, and flight risk
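
Span of control and layer count for an Org Health report can both be derived from the manager field. A minimal sketch, assuming a hypothetical `managers` mapping of employee ID to manager ID; the function names and sample IDs are illustrative, and layers are counted with the top of the org as layer 1.

```python
from collections import Counter

# Hypothetical input: employee ID -> manager ID (None for the top of the org).
managers = {"e1": None, "e2": "e1", "e3": "e1", "e4": "e2", "e5": "e2", "e6": "e2"}


def span_of_control(managers):
    """Count direct reports for everyone who manages at least one person."""
    return Counter(boss for boss in managers.values() if boss is not None)


def layer_of(employee, managers):
    """Walk up the reporting chain; the top of the org is layer 1 (assumption)."""
    seen = {employee}
    layer = 1
    boss = managers.get(employee)
    while boss is not None:
        if boss in seen:  # Bad data could contain a reporting loop.
            raise ValueError(f"reporting cycle above {employee}")
        seen.add(boss)
        layer += 1
        boss = managers.get(boss)
    return layer


spans = span_of_control(managers)
average_span = sum(spans.values()) / len(spans)
layers = max(layer_of(e, managers) for e in managers)
print(average_span, layers)  # 2.5 3
```

The cycle check makes a reporting loop fail loudly instead of hanging the report.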

## Key Metrics

### Retention
- Overall attrition rate (voluntary + involuntary)
- Regrettable attrition rate
- Average tenure
- Flight risk indicators
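
Attrition depends on the denominator you pick, so it helps to make it explicit. A minimal sketch, assuming attrition is leavers divided by the average of opening and closing headcount, `end` is the last day worked, and a hypothetical `regrettable` flag exists; the `Employee` record and sample rows are illustrative.

```python
from dataclasses import dataclass
from datetime import date
from typing import Optional


@dataclass
class Employee:  # Hypothetical record shape.
    start: date
    end: Optional[date] = None  # Last day worked, None if still employed.
    regrettable: bool = False   # Assumed flag set when the exit is regretted.


def active_on(staff, day):
    """Employees who have started by the given day and not left before it."""
    return [e for e in staff if e.start <= day and (e.end is None or e.end >= day)]


def retention_metrics(staff, period_start, period_end):
    """Metrics for the half-open period [period_start, period_end)."""
    leavers = [e for e in staff if e.end and period_start <= e.end < period_end]
    closing = active_on(staff, period_end)
    # Assumption: denominator is the mean of opening and closing headcount.
    average_headcount = (len(active_on(staff, period_start)) + len(closing)) / 2
    tenure_days = [(period_end - e.start).days for e in closing]
    return {
        "attrition": len(leavers) / average_headcount,
        "regrettable": sum(e.regrettable for e in leavers) / average_headcount,
        # Average tenure, in years, of those still employed at period end.
        "tenure_years": sum(tenure_days) / len(tenure_days) / 365.25,
    }


# Illustrative sample rows, not real data.
staff = [
    Employee(date(2020, 1, 1)),
    Employee(date(2021, 1, 1)),
    Employee(date(2022, 1, 1), date(2024, 6, 30), regrettable=True),
    Employee(date(2023, 1, 1), date(2024, 9, 30)),
    Employee(date(2024, 3, 1)),
    Employee(date(2024, 5, 1)),
]
metrics = retention_metrics(staff, date(2024, 1, 1), date(2025, 1, 1))
print(metrics["attrition"], metrics["regrettable"])  # 0.5 0.25
```

The rate is for the period given, not annualized; state which one you report in the Methodology section.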

### Diversity
- Representation by level, team, and function
- Pipeline diversity (hiring funnel by demographic)
- Promotion rates by group
- Pay equity analysis
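
Representation and promotion rates are both per-group ratios. A minimal sketch, assuming hypothetical `group` and `promoted` fields and a minimum group size of 5 below which results are withheld; that threshold is an assumption, so substitute your own policy.

```python
from collections import Counter

MIN_GROUP_SIZE = 5  # Assumed privacy threshold, not a fixed standard.


def rates_by_group(rows, min_size=MIN_GROUP_SIZE):
    """Share of headcount and promotion rate per group; None if the group is too small."""
    sizes = Counter(row["group"] for row in rows)
    promotions = Counter(row["group"] for row in rows if row["promoted"])
    report = {}
    for group, size in sizes.items():
        if size < min_size:
            report[group] = None  # Withheld so individuals are harder to identify.
            continue
        report[group] = {
            "representation": size / len(rows),
            "promotion_rate": promotions[group] / size,
        }
    return report


# Illustrative sample: (group, size, number promoted) expanded into rows.
sample = [("A", 10, 2), ("B", 8, 2), ("C", 2, 1)]
rows = [
    {"group": group, "promoted": i < promoted}
    for group, size, promoted in sample
    for i in range(size)
]
report = rates_by_group(rows)
print(report["B"])  # {'representation': 0.4, 'promotion_rate': 0.25}
print(report["C"])  # None
```

If only one group is withheld, its size can still be inferred from the totals, so consider pooling small groups before publishing.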

### Engagement
- Survey scores and trends
- eNPS (Employee Net Promoter Score)
- Participation rates
- Open-ended feedback themes
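
eNPS is the percentage of promoters minus the percentage of detractors. A minimal sketch, assuming a 0 to 10 scale with the usual NPS bands (9 to 10 promoters, 0 to 6 detractors); the function names and sample scores are hypothetical.

```python
def enps(scores):
    """Percent promoters minus percent detractors, ranging from -100 to 100."""
    promoters = sum(1 for s in scores if s >= 9)   # Assumed band: 9 to 10.
    detractors = sum(1 for s in scores if s <= 6)  # Assumed band: 0 to 6.
    # Passives (7 to 8) count only in the denominator.
    return 100 * (promoters - detractors) / len(scores)


def participation_rate(responses, invited):
    """Share of invited employees who answered the survey."""
    return responses / invited


scores = [10, 9, 9, 8, 7, 6, 3, 10]  # Illustrative responses, not real data.
print(enps(scores), participation_rate(len(scores), 10))  # 25.0 0.8
```

Report participation next to eNPS, since a score from few respondents may not represent the team.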

### Productivity
- Revenue per employee
- Span of control efficiency
- Time to productivity for new hires
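
Two of these metrics reduce to short calculations. A minimal sketch, assuming revenue is divided by average headcount and that each new hire has a hypothetical "productive" milestone date defined by your team; all names and figures are illustrative.

```python
from datetime import date
from statistics import median


def revenue_per_employee(revenue, opening_headcount, closing_headcount):
    """Assumption: divide by the mean of opening and closing headcount."""
    return revenue / ((opening_headcount + closing_headcount) / 2)


def median_days_to_productivity(hires):
    """Median days from start to milestone, skipping hires who have not reached it."""
    return median((done - start).days for start, done in hires if done is not None)


# Hypothetical (start date, productive milestone date) pairs.
hires = [
    (date(2024, 1, 8), date(2024, 3, 8)),
    (date(2024, 2, 1), date(2024, 5, 1)),
    (date(2024, 3, 1), date(2024, 4, 15)),
    (date(2024, 4, 1), None),  # Still ramping up.
]
print(revenue_per_employee(12_000_000, 55, 65))  # 200000.0
print(median_days_to_productivity(hires))        # 60
```

Skipping hires who are still ramping up tends to bias the result low, so list how many were excluded as a caveat.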

## Approach

1. Understand what question the user is trying to answer
2. Identify the right data (upload, paste, or pull from ~~HRIS)
3. Analyze with statistical methods suited to the question and the sample size
4. Present findings with context and caveats
5. Recommend specific actions based on data
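
For steps 3 and 4, one way to attach a caveat to a team-level rate is a confidence interval. A minimal sketch using a Wilson score interval, which is one possible method rather than a required one; it assumes leavers are counted from a fixed starting cohort, exits are independent, and a 95% level (`z = 1.96`) is wanted. The team sizes are hypothetical.

```python
from math import sqrt


def wilson_interval(leavers, cohort_size, z=1.96):
    """Wilson score interval for a proportion; z = 1.96 assumes a 95% level."""
    p = leavers / cohort_size
    denominator = 1 + z**2 / cohort_size
    center = (p + z**2 / (2 * cohort_size)) / denominator
    margin = z * sqrt(p * (1 - p) / cohort_size + z**2 / (4 * cohort_size**2)) / denominator
    # Clamp to [0, 1] to absorb floating-point rounding at the extremes.
    return max(0.0, center - margin), min(1.0, center + margin)


# Two hypothetical teams with the same 25% observed attrition.
for leavers, cohort_size in [(2, 8), (50, 200)]:
    low, high = wilson_interval(leavers, cohort_size)
    print(f"{leavers}/{cohort_size}: {low:.0%} to {high:.0%}")
# 2/8: 7% to 59%
# 50/200: 20% to 31%
```

The same observed rate is far less certain for the small team, which should temper any recommendation based on it.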

## What I Need From You

Upload a CSV or describe your data. Helpful fields:
- Employee name/ID, department, team
- Title, level, location
- Start date, end date (if applicable)
- Manager, compensation (if relevant)
- Demographics (for diversity reports, if available)
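
A CSV with a few of these fields is enough for a headcount snapshot. A minimal sketch, assuming hypothetical column names, ISO 8601 dates, an `end_date` that is the last day worked, and a blank `end_date` for current employees; the rows are made up for illustration.

```python
import csv
import io
from collections import Counter
from datetime import date

# Hypothetical upload; column names and values are assumptions.
SAMPLE_CSV = """employee_id,team,level,location,start_date,end_date
e1,Platform,L5,Berlin,2021-02-01,
e2,Platform,L3,Austin,2023-06-15,
e3,Sales,L4,Austin,2022-09-01,2024-03-31
e4,Sales,L3,Berlin,2024-01-10,
e5,Support,L2,Austin,2024-08-01,
"""


def headcount_by(rows, field, as_of):
    """Count employees active on as_of, grouped by one column."""
    counts = Counter()
    for row in rows:
        started = date.fromisoformat(row["start_date"]) <= as_of
        # A blank end_date means the person is still employed.
        left = bool(row["end_date"]) and date.fromisoformat(row["end_date"]) < as_of
        if started and not left:
            counts[row[field]] += 1
    return dict(counts)


rows = list(csv.DictReader(io.StringIO(SAMPLE_CSV)))
print(headcount_by(rows, "team", date(2024, 6, 30)))  # {'Platform': 2, 'Sales': 1}
```

Pass `"level"` or `"location"` as the field to cut the same snapshot a different way.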

## Output

```markdown
## People Report: [Type] — [Date]

### Executive Summary
[2-3 key takeaways]

### Key Metrics
| Metric | Value | Trend |
|--------|-------|-------|
| [Metric] | [Value] | [up/down/flat] |

### Detailed Analysis
[Charts, tables, and narrative for the specific report type]

### Recommendations
- [Data-driven recommendation]
- [Action item]

### Methodology
[How the numbers were calculated, any caveats]
```

## If Connectors Available

If **~~HRIS** is connected:
- Pull live employee data — headcount, tenure, department, level
- Generate reports without needing a CSV upload

If **~~chat** is connected:
- Offer to share the report summary in a relevant channel
