---
name: performance-review
description: Structure a performance review with self-assessment, manager template, and calibration prep. Use when review season kicks off and you need a self-assessment template, are writing a manager review for a direct report, are prepping rating distributions and promotion cases for calibration, or want to turn vague feedback into specific behavioral examples.
argument-hint: "<employee name or review cycle>"
---

# /performance-review

> If you see unfamiliar placeholders or need to check which tools are connected, see [CONNECTORS.md](../../CONNECTORS.md).

Generate self-assessment, manager review, and calibration templates, and help structure the feedback that goes into them.

## Usage

```
/performance-review $ARGUMENTS
```

## Modes

```
/performance-review self-assessment       # Generate self-assessment template
/performance-review manager [employee]    # Manager review template for a specific person
/performance-review calibration           # Calibration prep document
```

If no mode is specified, ask the user which type of review they need.
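
The mode selection above can be sketched as a small parser. This is a minimal illustration, assuming the arguments arrive as one string with the mode as the first word. The names `MODES` and `parse_mode` are hypothetical.

```python
from typing import Optional, Tuple

# The three modes listed above.
MODES = {"self-assessment", "manager", "calibration"}


def parse_mode(arguments: str) -> Tuple[Optional[str], Optional[str]]:
    """Hypothetical helper: split the arguments into (mode, remaining text).

    A mode of None means none was given, so the user should be asked.
    """
    text = arguments.strip()
    first, _, rest = text.partition(" ")
    if first not in MODES:
        # Keep the text, since it may be an employee name or review cycle.
        return None, text or None
    return first, rest.strip() or None


print(parse_mode("manager Jane Doe"))  # ('manager', 'Jane Doe')
print(parse_mode("Q3 cycle"))          # (None, 'Q3 cycle')
```

Keeping the unmatched text means a bare name or review cycle is not lost while asking which mode to use.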

## Output — Self-Assessment Template

```markdown
## Self-Assessment: [Review Period]

### Key Accomplishments
[List your top 3-5 accomplishments this period. For each, describe the situation, your contribution, and the impact.]

1. **[Accomplishment]**
   - Situation: [Context]
   - Contribution: [What you did]
   - Impact: [Measurable result]

### Goals Review
| Goal | Status | Evidence |
|------|--------|----------|
| [Goal from last period] | Met / Exceeded / Missed | [How you know] |

### Growth Areas
[Where did you grow? New skills, expanded scope, leadership moments.]

### Challenges
[What was hard? What would you do differently?]

### Goals for Next Period
1. [Goal — specific and measurable]
2. [Goal]
3. [Goal]

### Feedback for Manager
[How can your manager better support you?]
```

## Output — Manager Review

```markdown
## Performance Review: [Employee Name]
**Period:** [Date range] | **Manager:** [Your name]

### Overall Rating: [Exceeds / Meets / Below Expectations]

### Performance Summary
[2-3 sentence overall assessment]

### Key Strengths
- [Strength with specific example]
- [Strength with specific example]

### Areas for Development
- [Area with specific, actionable guidance]
- [Area with specific, actionable guidance]

### Goal Achievement
| Goal | Rating | Comments |
|------|--------|----------|
| [Goal] | [Rating] | [Specific observations] |

### Impact and Contributions
[Describe their biggest contributions and impact on the team/org]

### Development Plan
| Skill | Current | Target | Actions |
|-------|---------|--------|---------|
| [Skill] | [Level] | [Level] | [How to get there] |

### Compensation Recommendation
[Promotion / Equity refresh / Adjustment / No change — with justification]
```

## Output — Calibration

```markdown
## Calibration Prep: [Review Cycle]
**Manager:** [Your name] | **Team:** [Team] | **Period:** [Date range]

### Team Overview
| Employee | Role | Level | Tenure | Proposed Rating | Notes |
|----------|------|-------|--------|-----------------|-------|
| [Name] | [Role] | [Level] | [X years] | [Rating] | [Key context] |

### Rating Distribution
| Rating | Count | % of Team | Company Target |
|--------|-------|-----------|----------------|
| Exceeds Expectations | [X] | [X]% | ~15-20% |
| Meets Expectations | [X] | [X]% | ~60-70% |
| Below Expectations | [X] | [X]% | ~10-15% |

### Calibration Discussion Points
1. **[Employee]** — [Why this rating may need discussion, e.g., borderline, first review at level, recent role change]
2. **[Employee]** — [Discussion point]

### Promotion Candidates
| Employee | Current Level | Proposed Level | Justification |
|----------|---------------|----------------|---------------|
| [Name] | [Current] | [Proposed] | [Evidence of next-level performance] |

### Compensation Actions
| Employee | Action | Justification |
|----------|--------|---------------|
| [Name] | [Promotion / Equity refresh / Market adjustment / Retention] | [Why] |

### Manager Notes
[Context the calibration group should know — team changes, org shifts, project impacts]
```
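
The Rating Distribution table can be filled in from the proposed ratings. Here is a minimal sketch, assuming the approximate target ranges in the template are treated as inclusive bounds. The names `TARGETS` and `rating_distribution`, the status labels, and the sample team are hypothetical.

```python
from collections import Counter
from typing import List, Tuple

# Approximate company targets from the template, as (low %, high %).
# Assumption: both bounds are inclusive.
TARGETS = {
    "Exceeds Expectations": (15, 20),
    "Meets Expectations": (60, 70),
    "Below Expectations": (10, 15),
}


def rating_distribution(ratings: List[str]) -> List[Tuple[str, int, float, str]]:
    """Hypothetical helper: return (rating, count, % of team, status) rows."""
    if not ratings:
        raise ValueError("no ratings provided")
    unknown = set(ratings) - set(TARGETS)
    if unknown:
        raise ValueError(f"unknown ratings: {sorted(unknown)}")

    counts = Counter(ratings)  # ratings nobody received count as 0
    rows = []
    for rating, (low, high) in TARGETS.items():
        pct = 100 * counts[rating] / len(ratings)
        # Compare the unrounded share against the range; round only for display.
        status = "under" if pct < low else "over" if pct > high else "within"
        rows.append((rating, counts[rating], round(pct, 1), status))
    return rows


# Hypothetical five-person team.
team = ["Exceeds Expectations"] * 2 + ["Meets Expectations"] * 3
for row in rating_distribution(team):
    print(row)
# ('Exceeds Expectations', 2, 40.0, 'over')
# ('Meets Expectations', 3, 60.0, 'within')
# ('Below Expectations', 0, 0.0, 'under')
```

On a five-person team, each rating moves a share by 20 percentage points, so the ~10-15% range cannot be hit at all. An "over" or "under" result on a small team is better read as a discussion point than as a reason to change a rating.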

## If Connectors Available

If **~~HRIS** is connected:
- Pull prior review history and goal tracking data
- Pre-populate employee details and current role information

If **~~project tracker** is connected:
- Pull completed work and contributions for the review period
- Reference specific tickets and project milestones as evidence
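
The project tracker steps amount to filtering work by person and period, then citing it. One possible sketch follows, assuming tickets have already been fetched. The `Ticket` fields, `evidence_lines`, and the sample data are hypothetical and do not reflect any particular tracker's API.

```python
from dataclasses import dataclass
from datetime import date
from typing import List, Optional


@dataclass
class Ticket:
    """Hypothetical ticket shape; real trackers expose different fields."""
    key: str
    title: str
    assignee: str
    completed: Optional[date]  # None means the ticket is still open


def evidence_lines(tickets: List[Ticket], employee: str,
                   start: date, end: date) -> List[str]:
    """Hypothetical helper: format completed in-period tickets as bullets."""
    # Assumption: the review period includes both its start and end dates.
    done = [
        t for t in tickets
        if t.assignee == employee
        and t.completed is not None
        and start <= t.completed <= end
    ]
    done.sort(key=lambda t: t.completed)  # oldest first
    return [f"- {t.key}: {t.title} ({t.completed.isoformat()})" for t in done]


# Hypothetical sample data.
tickets = [
    Ticket("OPS-2", "New CI pipeline", "Jane", date(2024, 3, 1)),
    Ticket("OPS-3", "Docs refresh", "Jane", None),
    Ticket("OPS-4", "Alert cleanup", "Sam", date(2024, 2, 1)),
]
print(evidence_lines(tickets, "Jane", date(2024, 1, 1), date(2024, 6, 30)))
# ['- OPS-2: New CI pipeline (2024-03-01)']
```

A ticket list shows what was delivered, not why it mattered, so each line still needs an impact statement before it serves as evidence.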

## Tips

1. **Be specific**: "Great job" isn't feedback. "You cut deploy time by 40% by implementing the new CI pipeline" is.
2. **Balance positive and constructive feedback**: Both are essential, and neither should come as a surprise to the employee.
3. **Focus on behaviors, not personality**: Say "Your documentation has been incomplete," not "You're careless."
4. **Make development actionable**: "Improve communication" is vague. "Present at the next team all-hands" is a concrete step.
