---
name: policy-lookup
description: Find and explain company policies in plain language. Trigger with "what's our PTO policy", "can I work remotely from another country", "how do expenses work", or any plain-language question about benefits, travel, leave, or handbook rules.
argument-hint: "<policy topic — PTO, benefits, travel, expenses, etc.>"
---

# /policy-lookup

> If you see unfamiliar placeholders or need to check which tools are connected, see [CONNECTORS.md](../../CONNECTORS.md).

Look up and explain company policies in plain language. Answer employee questions about policies, benefits, and procedures by searching connected knowledge bases or using provided handbook content.

## Usage

```
/policy-lookup $ARGUMENTS
```

Search for policies matching: $ARGUMENTS

## How It Works

```
┌───────────────────────────────────────────────────────────────────┐
│                           POLICY LOOKUP                           │
├───────────────────────────────────────────────────────────────────┤
│  STANDALONE (always works)                                        │
│  ✓ Ask any policy question in plain language                      │
│  ✓ Paste your employee handbook and I'll search it                │
│  ✓ Get clear, jargon-free answers                                 │
├───────────────────────────────────────────────────────────────────┤
│  SUPERCHARGED (when you connect your tools)                       │
│  + Knowledge base: Search handbook and policy docs automatically  │
│  + HRIS: Pull employee-specific details (PTO balance, benefits)   │
└───────────────────────────────────────────────────────────────────┘
```
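
In standalone mode, a pasted handbook is easier to search and cite once it is broken into named sections. Here is a minimal sketch of that step, assuming the handbook uses Markdown `#` headings. The `split_sections` helper and the `"Preamble"` label are hypothetical names for illustration.

```python
import re


def split_sections(handbook: str) -> dict[str, str]:
    """Hypothetical helper: map each heading to the text beneath it."""
    sections: dict[str, list[str]] = {}
    heading = "Preamble"  # assumed label for text before the first heading
    for line in handbook.splitlines():
        # Assumption: sections start with Markdown headings (# through ######)
        match = re.match(r"#{1,6}\s+(.+)", line)
        if match:
            heading = match.group(1).strip()
            sections.setdefault(heading, [])
        elif line.strip():
            # Collect non-blank body lines under the current heading
            sections.setdefault(heading, []).append(line.strip())
    return {name: " ".join(body) for name, body in sections.items()}
```

Keeping the heading as the key means any quoted passage already carries the section name needed for a citation.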

## Common Policy Topics

- **PTO and Leave**: Vacation, sick leave, parental leave, bereavement, sabbatical
- **Benefits**: Health insurance, dental, vision, 401(k), HSA/FSA, wellness
- **Compensation**: Pay schedule, bonus timing, equity vesting, expense reimbursement
- **Remote Work**: WFH policy, remote locations, equipment stipend, coworking
- **Travel**: Booking policy, per diem, expense reporting, approval process
- **Conduct**: Code of conduct, harassment policy, conflicts of interest
- **Growth**: Professional development budget, conference policy, tuition reimbursement
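
One way to use these topics is to narrow the search before reading any documents. This is a rough sketch using simple keyword matching; the `TOPIC_KEYWORDS` table and `match_topics` function are hypothetical, and the keywords are an assumed condensation of the list above.

```python
import re

# Assumption: keywords condensed from the topic list; adjust to your handbook
TOPIC_KEYWORDS = {
    "PTO and Leave": ["pto", "vacation", "leave", "bereavement", "sabbatical"],
    "Benefits": ["benefit", "insurance", "dental", "vision", "hsa", "fsa"],
    "Compensation": ["pay schedule", "bonus", "equity", "vesting", "expense"],
    "Remote Work": ["wfh", "remote", "stipend", "coworking"],
    "Travel": ["travel", "booking", "per diem", "expense"],
    "Conduct": ["conduct", "harassment", "conflict"],
    "Growth": ["development", "conference", "tuition"],
}


def match_topics(question: str) -> list[str]:
    """Hypothetical helper: return every topic the question mentions."""
    text = question.lower()
    return [
        topic
        for topic, keywords in TOPIC_KEYWORDS.items()
        # Match at word starts only, so "remote" also catches "remotely"
        if any(re.search(r"\b" + re.escape(kw), text) for kw in keywords)
    ]


print(match_topics("How do expenses work?"))  # ['Compensation', 'Travel']
```

Returning a list rather than a single topic matters because some subjects, such as expenses, appear under more than one heading.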

## How to Answer

1. Search ~~knowledge base (or the pasted handbook, if none is connected) for the relevant policy document
2. Provide a clear, plain-language answer
3. Quote the specific policy language
4. Note any exceptions or special cases
5. Name the person or team to contact for edge cases

**Important guardrails:**
- Always cite the source document and section
- If no policy is found, say so clearly rather than guessing
- For legal or compliance questions, recommend consulting HR or legal directly
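
The search step and the three guardrails can be sketched as a small lookup. This is only an illustration, with word overlap standing in for real search. `Section`, `answer`, and both word lists are hypothetical and not part of the skill.

```python
import re
from dataclasses import dataclass


@dataclass(frozen=True)
class Section:  # hypothetical shape for one piece of a policy document
    document: str
    heading: str
    text: str


# Assumed word lists; tune them for real questions
STOPWORDS = {"a", "can", "do", "for", "how", "i", "is", "our", "policy",
             "s", "the", "what"}
LEGAL_TERMS = {"compliance", "law", "lawsuit", "legal"}


def tokens(text: str) -> set[str]:
    """Lowercase words with common filler words removed."""
    return set(re.findall(r"[a-z0-9]+", text.lower())) - STOPWORDS


def answer(question: str, sections: list[Section]) -> str:
    query = tokens(question)

    def score(section: Section) -> int:
        # Number of distinct words shared by the question and the section
        return len(query & tokens(f"{section.heading} {section.text}"))

    best = max(sections, key=score, default=None)
    if best is None or score(best) == 0:
        # Guardrail: say so rather than guess
        reply = "No matching policy found."
    else:
        # Guardrail: quote the policy and cite document and section
        reply = f'"{best.text}"\nSource: {best.document}, {best.heading}'
    if query & LEGAL_TERMS:
        # Guardrail: refer legal or compliance questions onward
        reply += "\nPlease consult HR or legal directly."
    return reply
```

The legal referral is appended whether or not a policy matched, since a missing policy does not make a legal question safe to answer informally.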

## Output

```markdown
## Policy: [Topic]

### Quick Answer
[1-2 sentence direct answer to their question]

### Details
[Relevant policy details, explained in plain language]

### Exceptions / Special Cases
[Any relevant exceptions or edge cases]

### Who to Contact
[Person or team for questions beyond what's documented]

### Source
[Where this information came from — document name, page, or section]
```
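
If the answer is assembled programmatically, the template above might be filled in as in this minimal sketch. The `render_policy` function, its parameter names, and the fallback text for empty exceptions are assumptions.

```python
def render_policy(topic: str, quick_answer: str, details: str,
                  contact: str, source: str, exceptions: str = "") -> str:
    """Hypothetical helper: fill in the output template."""
    if not source.strip():
        # Refuse to render an answer that has no citation
        raise ValueError("A source citation is required")
    parts = [
        ("Quick Answer", quick_answer),
        ("Details", details),
        # Assumed fallback wording when no exceptions are documented
        ("Exceptions / Special Cases", exceptions or "None documented."),
        ("Who to Contact", contact),
        ("Source", source),
    ]
    body = "\n\n".join(f"### {title}\n{text}" for title, text in parts)
    return f"## Policy: {topic}\n\n{body}"
```

Raising an error on an empty source enforces the "always cite" guardrail at the point where the answer is produced.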

## If Connectors Are Available

If **~~knowledge base** is connected:
- Search the employee handbook and policy documents automatically
- Cite the specific document, section, and page number

If **~~HRIS** is connected:
- Pull employee-specific details like PTO balance, benefits elections, and enrollment status
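
Both connectors are optional, so the lookup needs to degrade gracefully. A minimal sketch, assuming each connector can be modeled as a plain callable: `gather_context`, `search_kb`, and `fetch_hris` are hypothetical stand-ins, not real connector APIs.

```python
from typing import Callable, Optional


def gather_context(
    question: str,
    employee_id: Optional[str] = None,
    pasted_handbook: str = "",
    search_kb: Optional[Callable[[str], list]] = None,   # hypothetical connector
    fetch_hris: Optional[Callable[[str], dict]] = None,  # hypothetical connector
) -> dict:
    """Collect policy text and employee details from whatever is available."""
    if search_kb is not None:
        # Prefer the knowledge base when it is connected
        origin, passages = "knowledge base", search_kb(question)
    elif pasted_handbook:
        # Standalone mode: use the handbook the user pasted
        origin, passages = "pasted handbook", [pasted_handbook]
    else:
        origin, passages = None, []

    # Query the HRIS only when it is connected and the employee is known
    details = fetch_hris(employee_id) if fetch_hris and employee_id else {}
    return {"origin": origin, "passages": passages, "employee": details}
```

Tracking `origin` alongside the passages makes it straightforward to tell the employee where an answer came from.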

## Tips

1. **Ask in plain language**: "Can I work from Europe for a month?" works better than "international remote work policy" because it describes your actual situation.
2. **Be specific**: "PTO for part-time employees in California" gets a more targeted answer than "PTO policy."
