---
name: recruiting-pipeline
description: Track and manage recruiting pipeline stages. Trigger with "recruiting update", "candidate pipeline", "how many candidates", "hiring status", or when the user discusses sourcing, screening, interviewing, or extending offers.
---

# Recruiting Pipeline

Help manage the recruiting pipeline from sourcing through offer acceptance.

## Pipeline Stages

| Stage | Description | Key Actions |
|-------|-------------|-------------|
| Sourced | Candidate identified and contacted | Personalized outreach |
| Screen | Phone/video screen | Evaluate basic fit |
| Interview | On-site or panel interviews | Structured evaluation |
| Debrief | Team hiring decision | Calibrate interviewer feedback |
| Offer | Offer extended | Compensation package, negotiation |
| Accepted | Offer accepted | Transition to onboarding |
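
One way to answer "how many candidates are at each stage?" is to treat the stages as an ordered sequence. Here is a minimal sketch, assuming candidates move forward one stage at a time. The stage names come from the table; `Stage`, `next_stage`, `count_by_stage`, and the sample candidates are hypothetical.

```python
from collections import Counter
from enum import IntEnum


class Stage(IntEnum):
    """Hypothetical enum: the stages from the table, in pipeline order."""
    SOURCED = 1
    SCREEN = 2
    INTERVIEW = 3
    DEBRIEF = 4
    OFFER = 5
    ACCEPTED = 6


def next_stage(stage: Stage) -> Stage:
    """Hypothetical helper. Assumption: candidates never skip a stage."""
    if stage is Stage.ACCEPTED:
        raise ValueError("Accepted is the final stage; transition to onboarding")
    return Stage(stage + 1)


def count_by_stage(candidates: dict[str, Stage]) -> dict[str, int]:
    """Hypothetical helper: headcount per stage, including empty stages."""
    counts = Counter(candidates.values())
    return {stage.name.title(): counts[stage] for stage in Stage}


# Made-up candidates, for illustration only.
pipeline = {"cand-a": Stage.SOURCED, "cand-b": Stage.SCREEN, "cand-c": Stage.SCREEN}
pipeline["cand-b"] = next_stage(pipeline["cand-b"])  # Screen -> Interview
snapshot = count_by_stage(pipeline)
print(snapshot)
```

Reporting empty stages as zero keeps gaps visible in a status update. The sketch does not model rejections or withdrawals, since the table lists no exit stage.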

## Metrics to Track

- **Pipeline velocity**: Days candidates spend in each stage
- **Conversion rates**: Share of candidates who advance from one stage to the next (the remainder is drop-off)
- **Source effectiveness**: Which sourcing channels produce hires
- **Offer acceptance rate**: Offers accepted divided by offers extended
- **Time to fill**: Days from requisition open to offer accepted
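
All five metrics can be derived from the date each candidate entered each stage. Here is a minimal sketch, assuming those dates are recorded, days are calendar days, and velocity is reported as a mean. The `Candidate` record, the function names, and the sample data are hypothetical.

```python
from collections import Counter
from dataclasses import dataclass
from datetime import date
from statistics import mean

STAGES = ["Sourced", "Screen", "Interview", "Debrief", "Offer", "Accepted"]
STEPS = list(zip(STAGES, STAGES[1:]))  # consecutive (stage, next stage) pairs


@dataclass
class Candidate:
    """Hypothetical record. Assumption: one entry date per stage reached."""
    source: str
    entered: dict[str, date]


def velocity(cands: list[Candidate]) -> dict[str, float]:
    """Mean calendar days per stage, over candidates who advanced out of it."""
    result = {}
    for cur, nxt in STEPS:
        days = [(c.entered[nxt] - c.entered[cur]).days
                for c in cands if cur in c.entered and nxt in c.entered]
        if days:  # omit stages nobody has advanced out of yet
            result[cur] = mean(days)
    return result


def conversion(cands: list[Candidate]) -> dict[str, float]:
    """Share of candidates reaching each stage who also reached the next one."""
    result = {}
    for cur, nxt in STEPS:
        reached = [c for c in cands if cur in c.entered]
        if reached:  # avoid dividing by zero
            result[cur] = sum(nxt in c.entered for c in reached) / len(reached)
    return result


def hires_by_source(cands: list[Candidate]) -> Counter:
    """Number of accepted offers per sourcing channel."""
    return Counter(c.source for c in cands if "Accepted" in c.entered)


def time_to_fill(req_opened: date, hire: Candidate) -> int:
    """Calendar days from requisition open to offer accepted."""
    return (hire.entered["Accepted"] - req_opened).days


def history(*days: int) -> dict[str, date]:
    """Sample-data helper: map stages, in order, to days in March 2024."""
    return {stage: date(2024, 3, day) for stage, day in zip(STAGES, days)}


# Made-up candidates, for illustration only.
sample = [
    Candidate("referral", history(1, 4, 10, 12, 14, 18)),  # accepted
    Candidate("job board", history(2, 7, 15, 16, 20)),     # offer not accepted
    Candidate("job board", history(3)),                    # sourced only
]
print(velocity(sample))
print(conversion(sample))
print(hires_by_source(sample))
print(time_to_fill(date(2024, 3, 1), sample[0]))  # 17
```

Under these assumptions, offer acceptance rate is the `"Offer"` entry of `conversion` (0.5 for the sample). Candidates still waiting in a stage count as not converted, so rates for an open requisition can read low until those decisions land.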

## If an ATS Is Connected

When an applicant tracking system (ATS) is connected, pull candidate data from it automatically, update candidate statuses, and track pipeline metrics in real time.
